# Overview
Source: https://modelcontextprotocol.io/specification/2026-07-28/basic/transports/index

This page defines what a transport must provide to carry MCP messages, the
standard transport bindings, and the requirements for defining new ones.

Protocol semantics are identical on every transport. A transport is a
**binding**: it defines how messages are framed and delivered, how request
metadata is carried, and how cancellation and termination are signaled. It
does not define what the messages mean: the
[message patterns](/specification/2026-07-28/basic/patterns) are part of the core
protocol and are the same on every binding. The binding pages specify the
standard transports:

1. [stdio](/specification/2026-07-28/basic/transports/stdio): newline-delimited
   messages over the standard streams of a client-launched subprocess.
2. [Streamable HTTP](/specification/2026-07-28/basic/transports/streamable-http):
   each client message is an HTTP POST to a single MCP endpoint; replies
   arrive as a JSON object or a request-scoped Server-Sent Events (SSE) stream.

Clients and servers can also implement
[custom transports](#custom-transports).
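
Because a Streamable HTTP reply can take either form, a client needs a branch
for each. The following non-normative sketch assumes the two forms are
distinguished by the standard media types `application/json` and
`text/event-stream`, that each SSE event carries one JSON-RPC message in its
`data` field, and that the body is already fully buffered. The name
`parse_reply` is hypothetical.

```python
import json
import re
from typing import Any


def parse_reply(content_type: str, body: bytes) -> list[dict[str, Any]]:
    """Hypothetical helper: return the JSON-RPC messages in one HTTP reply."""
    media_type = content_type.split(";")[0].strip().lower()
    text = body.decode("utf-8")

    if media_type == "application/json":
        return [json.loads(text)]  # a single JSON object

    if media_type == "text/event-stream":
        messages: list[dict[str, Any]] = []
        data: list[str] = []
        # SSE lines end in CRLF, LF, or CR; drop the unterminated last piece.
        for line in re.split(r"\r\n|\n|\r", text)[:-1]:
            if line.startswith("data:"):
                data.append(line[5:].removeprefix(" "))
            elif line == "":  # a blank line ends the current event
                payload = "\n".join(data)
                if payload:
                    # Assumption: one JSON-RPC message per event.
                    messages.append(json.loads(payload))
                data = []
            # Comments and other SSE fields are ignored in this sketch.
        return messages

    raise ValueError(f"unexpected media type: {media_type}")
```

A production client would process SSE events as they arrive instead of
buffering the whole stream.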

## Messages

MCP uses JSON-RPC to encode messages. JSON-RPC messages **MUST** be UTF-8
encoded.
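
A minimal, non-normative sketch of enforcing the encoding at the transport
boundary; the names `encode_message` and `decode_message` are hypothetical.

```python
import json
from typing import Any


def encode_message(message: dict[str, Any]) -> bytes:
    """Hypothetical helper: serialize one JSON-RPC message as UTF-8 bytes."""
    return json.dumps(message, ensure_ascii=False).encode("utf-8")


def decode_message(data: bytes) -> dict[str, Any]:
    """Hypothetical helper: parse one message, accepting only UTF-8 input."""
    # Decode explicitly: json.loads on raw bytes also accepts UTF-16 and UTF-32.
    return json.loads(data.decode("utf-8"))
```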

A binding **MUST** deliver client-sent *requests* and *notifications* to the
server, and server-sent *responses* and *notifications* to the client. No
other message direction exists: per the
[message patterns](/specification/2026-07-28/basic/patterns), servers do not
initiate JSON-RPC requests and clients do not send JSON-RPC responses.
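
The direction rule can be sketched as a check over the JSON-RPC 2.0 message
shapes: a request has `method` and `id`, a notification has `method` but no
`id`, and a response has `result` or `error`. The sketch is non-normative, and
the names `ALLOWED`, `message_kind`, and `is_allowed` are hypothetical.

```python
from typing import Any

# Hypothetical table: which message kinds each side may send.
ALLOWED = {
    "client": {"request", "notification"},
    "server": {"response", "notification"},
}


def message_kind(message: dict[str, Any]) -> str:
    """Hypothetical helper: classify a message by the members it carries."""
    if "method" in message:
        return "request" if "id" in message else "notification"
    if "result" in message or "error" in message:
        return "response"
    raise ValueError("not a JSON-RPC message")


def is_allowed(sender: str, message: dict[str, Any]) -> bool:
    """Hypothetical helper: True if `sender` may send this kind of message."""
    return message_kind(message) in ALLOWED[sender]
```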

## Request Metadata

All protocol metadata travels in the message body: every request carries its
protocol version and client capabilities in
[`_meta.io.modelcontextprotocol/*`](/specification/2026-07-28/basic/index#_meta)
fields.
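
A non-normative sketch of attaching this metadata to each request. It assumes
`_meta` sits inside `params` and that the field suffixes are
`protocolVersion` and `clientCapabilities`; this page names only the prefix,
so the linked `_meta` section governs the actual names. `build_request` is a
hypothetical helper.

```python
from typing import Any

PREFIX = "io.modelcontextprotocol/"


def build_request(
    request_id: int,
    method: str,
    params: dict[str, Any],
    version: str,
    capabilities: dict[str, Any],
) -> dict[str, Any]:
    """Hypothetical helper: build a request that carries its own metadata."""
    meta = {
        **params.get("_meta", {}),  # keep any caller-supplied _meta entries
        # Assumption: these two suffixes are illustrative field names.
        PREFIX + "protocolVersion": version,
        PREFIX + "clientCapabilities": capabilities,
    }
    return {
        "jsonrpc": "2.0",
        "id": request_id,
        "method": method,
        "params": {**params, "_meta": meta},  # assumption: _meta is in params
    }
```

Since the metadata is added per request, the server can read the version and
capabilities from the message alone, whichever binding delivered it.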

A binding **MAY** additionally mirror selected body fields into envelope
metadata. The Streamable HTTP transport mirrors them into
[HTTP headers](/specification/2026-07-28/basic/transports/streamable-http#request-metadata)
so that intermediaries can route and inspect requests without parsing the
body. The body remains the source of truth; bindings that mirror metadata
define how mismatches are rejected.
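
A non-normative sketch of mirroring: the sender derives headers from the body,
and the receiver recomputes them from the body to detect disagreement. The
header `Mcp-Method` is the one Streamable HTTP uses to mirror `method`; both
function names are hypothetical, and each binding defines its own fields and
rejection behavior.

```python
from typing import Any


def mirror_headers(message: dict[str, Any]) -> dict[str, str]:
    """Hypothetical helper: derive envelope headers from the body."""
    return {"Mcp-Method": message["method"]}


def find_mismatches(
    headers: dict[str, str], message: dict[str, Any]
) -> list[str]:
    """Hypothetical helper: list mirrored headers that disagree with the body."""
    # HTTP header names are case-insensitive, so normalize before the lookup.
    received = {name.lower(): value for name, value in headers.items()}
    return [
        name
        for name, expected in mirror_headers(message).items()
        if received.get(name.lower()) != expected
    ]
```

The expected values always come from the body, which keeps the body the
source of truth.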

## Cancellation

Each binding defines how a client abandons an in-flight request: on stdio
the client sends a `notifications/cancelled` notification; on Streamable
HTTP it closes the request's response stream. The protocol-level rules are
the same everywhere; see
[Cancellation](/specification/2026-07-28/basic/patterns/cancellation).
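
The two mechanisms can be sketched side by side. This non-normative example
assumes the notification identifies its target with a `requestId` parameter
(the linked page governs the exact shape) and models both streams as binary
file objects. The function names are hypothetical.

```python
import json
from typing import BinaryIO


def cancel_stdio(server_stdin: BinaryIO, request_id: int) -> None:
    """Hypothetical helper: one stream is shared, so name the request."""
    notification = {
        "jsonrpc": "2.0",
        "method": "notifications/cancelled",
        "params": {"requestId": request_id},  # assumed parameter name
    }
    server_stdin.write(json.dumps(notification).encode("utf-8") + b"\n")
    server_stdin.flush()


def cancel_streamable_http(response_stream: BinaryIO) -> None:
    """Hypothetical helper: the stream belongs to one request, so close it."""
    response_stream.close()
```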

## Custom Transports

Clients and servers **MAY** implement custom transports
to suit their needs. The protocol is transport-agnostic and can be
implemented over any communication channel that supports bidirectional
message exchange.

Implementers of custom transports **MUST** preserve the
JSON-RPC message format, the
[message patterns](/specification/2026-07-28/basic/patterns), and the per-request
metadata model. Custom transports **SHOULD** document their connection
establishment, message framing, and cancellation patterns to aid
interoperability.

Custom transports that run over a reliable bidirectional byte stream (e.g.,
Unix domain sockets or TCP) **SHOULD** reuse the
[stdio framing](/specification/2026-07-28/basic/transports/stdio) rather than
defining a new one: the stdio binding is newline-delimited JSON-RPC
over a byte stream, and only its process-lifecycle rules are specific to
standard streams.
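
A minimal, non-normative sketch of that framing over any binary stream, here
exercised on a local socket pair. The function names are hypothetical, and
treating an unterminated final line as an error is an assumption of the
sketch.

```python
import json
import socket
from typing import Any, BinaryIO, Iterator


def write_message(stream: BinaryIO, message: dict[str, Any]) -> None:
    """Hypothetical helper: write one message followed by a newline."""
    # Without `indent`, json.dumps emits no raw newlines: newlines inside
    # strings are escaped, so the delimiter is unambiguous.
    stream.write(json.dumps(message).encode("utf-8") + b"\n")
    stream.flush()


def read_messages(stream: BinaryIO) -> Iterator[dict[str, Any]]:
    """Hypothetical helper: yield one message per line until end of stream."""
    for line in stream:  # binary streams split lines on b"\n" only
        if not line.endswith(b"\n"):
            # Assumption: a partial final line means the peer disconnected.
            raise EOFError("stream ended in the middle of a message")
        yield json.loads(line.decode("utf-8"))


if __name__ == "__main__":
    left, right = socket.socketpair()
    with left, right, left.makefile("wb") as out, right.makefile("rb") as inp:
        write_message(
            out,
            {
                "jsonrpc": "2.0",
                "method": "notifications/cancelled",
                "params": {"requestId": 1},
            },
        )
        print(next(read_messages(inp)))
```

Neither function refers to sockets or processes, so the same pair works over
a subprocess's pipes.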

## Backward Compatibility

Earlier protocol revisions established a connection-scoped session with an
`initialize` handshake and allowed servers to initiate JSON-RPC requests.
Clients and servers that interoperate with those revisions detect whether the
counterpart uses one of them and fall back as described in
[Versioning: Backward Compatibility](/specification/2026-07-28/basic/versioning#backward-compatibility-with-initialization-based-versions),
which includes a compatibility matrix for implementers. Each binding page
describes its transport-specific detection mechanics.