# stdio
Source: https://modelcontextprotocol.io/specification/2026-07-28/basic/transports/stdio

In the **stdio** transport, the client launches the MCP server as a subprocess.
The two ends communicate over the subprocess's standard streams:

* The server reads JSON-RPC messages from `stdin` and writes JSON-RPC messages to
  `stdout`.
* Each message is a single JSON-RPC request, notification, or response.
* Messages are delimited by newlines and **MUST NOT** contain embedded newlines.
* The server **MAY** write UTF-8 strings to `stderr` for any logging purpose,
  including informational, debug, and error messages.
* The client **MAY** capture, forward, or ignore the server's `stderr` output and
  **SHOULD NOT** assume `stderr` output indicates error conditions.
* The server **MUST NOT** write anything to its `stdout` that is not a valid MCP
  message.
* The client **MUST NOT** write anything to the server's `stdin` that is not a
  valid MCP message.
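
The framing rules above can be sketched as follows. This is a minimal
illustration, assuming messages are UTF-8 encoded; `encode_message`,
`decode_message`, and `log` are hypothetical helper names, not part of the
protocol.

```python
import json
import sys


def encode_message(message: dict) -> bytes:
    """Hypothetical helper: serialize one message as one delimited line."""
    # Without `indent`, json.dumps emits no newlines of its own and escapes
    # newlines inside strings, so the only raw newline is the delimiter.
    # Assumption: the line is encoded as UTF-8.
    return json.dumps(message, separators=(",", ":")).encode("utf-8") + b"\n"


def decode_message(line: bytes) -> dict:
    """Hypothetical helper: parse one line read from the stream."""
    # The trailing newline is whitespace, which json.loads ignores.
    return json.loads(line.decode("utf-8"))


def log(text: str) -> None:
    """Hypothetical helper: server diagnostics go to stderr, never stdout."""
    print(text, file=sys.stderr)
```

Pretty-printed JSON would break this framing, because indentation introduces
embedded newlines.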

Standard streams are the canonical channel, but the process lifecycle is the
only part of this binding that depends on them. The wire format (one JSON-RPC
message per line over a reliable bidirectional byte stream) works unchanged
over Unix domain sockets, TCP connections, or any similar channel.
[Custom transports](/specification/2026-07-28/basic/transports#custom-transports)
built on such streams **SHOULD** reuse this framing and the message rules on
this page; only the subprocess-specific aspects (launch, `stderr`, shutdown
by closing the stream, process restart) need channel-specific equivalents.
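
As a rough sketch of such reuse, the example here carries the same framing over
a connected socket pair. Treating a half-close (`SHUT_WR`) as the equivalent of
closing `stdin` is an assumption about one possible custom transport; `send`,
`receive`, and `round_trip` are hypothetical names, and `_meta` is omitted for
brevity.

```python
import json
import socket
from typing import BinaryIO, Optional


def send(stream: BinaryIO, message: dict) -> None:
    """Hypothetical helper: write one message per line."""
    stream.write(json.dumps(message).encode("utf-8") + b"\n")
    stream.flush()


def receive(stream: BinaryIO) -> Optional[dict]:
    """Hypothetical helper: read one message, or None at end-of-file."""
    line = stream.readline()
    return json.loads(line) if line else None


def round_trip(message: dict) -> tuple:
    """Send one message, signal shutdown, and return two consecutive reads."""
    client_sock, server_sock = socket.socketpair()
    with client_sock, server_sock:
        with client_sock.makefile("wb") as outbound:
            send(outbound, message)
        # Assumption: a half-close stands in for closing the server's stdin.
        client_sock.shutdown(socket.SHUT_WR)
        with server_sock.makefile("rb") as inbound:
            return receive(inbound), receive(inbound)


first, second = round_trip(
    {"jsonrpc": "2.0", "id": 1, "method": "server/discover"}
)
```

The first read yields the request and the second reports end-of-file, much as
a stdio server would observe after the client closes `stdin`.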

## Sending Messages

The client sends messages by writing JSON-RPC *requests* and *notifications*
to the server's `stdin`, one message per line. The client **MUST NOT** write
JSON-RPC *responses*.
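
One way a client might enforce this rule is to check for the `method` member,
which JSON-RPC requests and notifications have and responses lack. In this
sketch `write_to_server` is a hypothetical name, an in-memory buffer stands in
for the subprocess pipe, and `_meta` is omitted for brevity.

```python
import io
import json
from typing import BinaryIO


def write_to_server(stdin: BinaryIO, message: dict) -> None:
    """Hypothetical helper: write a request or notification to the server."""
    # A message without "method" is neither a request nor a notification.
    if "method" not in message:
        raise ValueError("clients must not write JSON-RPC responses")
    stdin.write(json.dumps(message).encode("utf-8") + b"\n")
    # Flush so the message does not sit in a buffer while the client waits.
    stdin.flush()


# Assumption: BytesIO stands in for the server's stdin pipe.
pipe = io.BytesIO()
write_to_server(pipe, {"jsonrpc": "2.0", "id": 1, "method": "server/discover"})
```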

## Receiving Messages

The client reads server messages from `stdout`, one message per line. All
messages share this single channel; there are no per-request streams.

The server writes three kinds of messages:

1. *Responses* to client requests, correlated by JSON-RPC `id`.
2. *Notifications* that relate to an in-flight request, such as
   `notifications/progress` and `notifications/message`.
3. *Notifications* delivered for an active
   [`subscriptions/listen`][subscriptions-listen] request. Clients **MUST**
   correlate these using the `io.modelcontextprotocol/subscriptionId` field
   in `_meta`; see
   [`SubscriptionsListenRequest`][subscriptions-listen-request].

The server **MUST NOT** write JSON-RPC *requests* to `stdout`.
Server-to-client interactions are carried in
[`InputRequiredResult`][mrtr-input-required] replies; see
[Multi Round-Trip Requests][mrtr].
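
Because all three kinds of message share one channel, a client needs to
demultiplex them. A minimal sketch, assuming `_meta` is nested under a
notification's `params`; `route` and the labels it returns are hypothetical.

```python
from typing import Any

SUBSCRIPTION_KEY = "io.modelcontextprotocol/subscriptionId"


def route(message: dict) -> tuple[str, Any]:
    """Hypothetical helper: return a label and the key used to correlate."""
    if "method" not in message:
        # No method: a response, correlated by its JSON-RPC id.
        return "response", message.get("id")
    if "id" in message:
        # Method plus id is a request, which the server must not write.
        raise ValueError("unexpected JSON-RPC request from server")
    # Assumption: _meta is located inside params.
    meta = message.get("params", {}).get("_meta", {})
    if SUBSCRIPTION_KEY in meta:
        return "subscription", meta[SUBSCRIPTION_KEY]
    # Remaining notifications relate to an in-flight request; the caller
    # handles them according to their method.
    return "notification", message["method"]
```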

[mrtr]: /specification/2026-07-28/basic/patterns/mrtr

[mrtr-input-required]: /specification/2026-07-28/basic/patterns/mrtr#inputrequiredresult

[subscriptions-listen]: /specification/2026-07-28/basic/patterns/subscriptions

[subscriptions-listen-request]: /specification/2026-07-28/schema#subscriptionslistenrequest

## Request Metadata

All request metadata for the stdio transport is carried inline in the
JSON-RPC message body. The protocol version, per-request capabilities, and
optional client identity live in
[`_meta.io.modelcontextprotocol/*`][meta-fields];
the method name and arguments live in the standard JSON-RPC `method` and
`params` members. There is no
header layer.
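
To illustrate, the sketch here builds a request whose metadata travels entirely
in the body. The key suffixes (`protocolVersion`, `clientCapabilities`,
`clientInfo`), the placement of `_meta` under `params`, and the `name` and
`arguments` parameters are assumptions that should be checked against the
schema; `build_request` and the `echo` tool are hypothetical.

```python
from typing import Optional

PREFIX = "io.modelcontextprotocol/"


def build_request(
    request_id: int,
    method: str,
    params: dict,
    version: str,
    capabilities: dict,
    client_info: Optional[dict] = None,
) -> dict:
    """Hypothetical helper: attach per-request metadata inline."""
    # Assumption: these key suffixes match the schema's _meta field names.
    meta = {
        PREFIX + "protocolVersion": version,
        PREFIX + "clientCapabilities": capabilities,
    }
    # Client identity is optional, so it is added only when provided.
    if client_info is not None:
        meta[PREFIX + "clientInfo"] = client_info
    return {
        "jsonrpc": "2.0",
        "id": request_id,
        "method": method,
        # Assumption: _meta sits beside the method's own parameters.
        "params": {**params, "_meta": meta},
    }


# Hypothetical tool name; "name" and "arguments" are assumed parameter names.
request = build_request(
    1, "tools/call", {"name": "echo", "arguments": {}}, "2026-07-28", {}
)
```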

[meta-fields]: /specification/2026-07-28/basic/index#_meta

## Cancellation

To cancel an in-flight request, the client **MUST** send a
`notifications/cancelled` notification referencing the request's ID. Because
stdio is a single shared bidirectional channel, there is no per-request stream
to close. Servers **SHOULD** stop work on a cancelled request as soon as
practical and **MUST NOT** send any further messages for it. See
[Cancellation][cancellation] for the full rules.
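
A server might honor these rules by routing all request-related output through
a gate that tracks which requests are still active. The notification names the
request in `params.requestId`. This sketch assumes that the server is
single-threaded; `cancel_notification` and `OutboundGate` are hypothetical.

```python
import io
import json
from typing import BinaryIO


def cancel_notification(request_id: int) -> dict:
    """Hypothetical client helper."""
    return {
        "jsonrpc": "2.0",
        "method": "notifications/cancelled",
        "params": {"requestId": request_id},
    }


class OutboundGate:
    """Hypothetical server helper that drops output for inactive requests."""

    def __init__(self, stdout: BinaryIO) -> None:
        self._stdout = stdout
        self._active = set()

    def begin(self, request_id: int) -> None:
        self._active.add(request_id)

    def is_active(self, request_id: int) -> bool:
        # Handlers can poll this to stop work as soon as practical.
        return request_id in self._active

    def on_cancelled(self, notification: dict) -> None:
        # discard() ignores IDs that are unknown or already finished.
        self._active.discard(notification["params"]["requestId"])

    def send(self, request_id: int, message: dict) -> bool:
        """Write the message only if its request is still active."""
        if request_id not in self._active:
            return False
        self._stdout.write(json.dumps(message).encode("utf-8") + b"\n")
        self._stdout.flush()
        if "method" not in message:
            # A response completes the request.
            self._active.discard(request_id)
        return True


# Assumption: BytesIO stands in for the server's stdout.
stdout = io.BytesIO()
gate = OutboundGate(stdout)
gate.begin(1)
gate.on_cancelled(cancel_notification(1))
sent = gate.send(
    1,
    {
        "jsonrpc": "2.0",
        "id": 1,
        "error": {"code": -32602, "message": "Invalid params"},
    },
)
```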

[cancellation]: /specification/2026-07-28/basic/patterns/cancellation

## Shutdown

The client **SHOULD** initiate shutdown by:

1. Closing the `stdin` of the child process (the server).
2. Waiting for the server to exit.
3. If the server does not exit within a reasonable time, forcibly terminating
   the process using the mechanism appropriate for the operating system.

On POSIX systems, forced termination typically escalates from
[`SIGTERM`][sigterm]
to `SIGKILL`. On Windows, where POSIX signals are not available, clients can
use [`TerminateProcess`][terminateprocess]
or [Job Objects][job-objects].
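
The shutdown sequence can be sketched with Python's `subprocess` module, where
`terminate()` sends `SIGTERM` on POSIX and calls `TerminateProcess` on Windows.
The `shutdown` name, the five-second grace period, and the stand-in server
command are assumptions for illustration.

```python
import subprocess
import sys


def shutdown(process: subprocess.Popen, grace: float = 5.0) -> int:
    """Hypothetical helper. Assumption: `grace` seconds is a reasonable wait."""
    try:
        process.stdin.close()  # Step 1: signal end-of-file to the server.
    except OSError:
        pass  # The pipe may already be broken if the server has exited.
    try:
        return process.wait(timeout=grace)  # Step 2: wait for a clean exit.
    except subprocess.TimeoutExpired:
        process.terminate()  # Step 3: SIGTERM on POSIX.
    try:
        return process.wait(timeout=grace)
    except subprocess.TimeoutExpired:
        process.kill()  # SIGKILL on POSIX; same as terminate() on Windows.
        return process.wait()


# Hypothetical stand-in server that exits once its stdin is closed.
server = subprocess.Popen(
    [sys.executable, "-c", "import sys; sys.stdin.read()"],
    stdin=subprocess.PIPE,
)
exit_code = shutdown(server)
```

A client that pipes the server's `stdout` may want to keep reading it while
waiting, since a server blocked on a full pipe cannot exit on its own.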

Servers **SHOULD** exit promptly when their `stdin` is closed or a read from it
returns end-of-file. This is the primary graceful-shutdown signal and the only
portable one, so honoring it reduces the need for forced termination.
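
On the server side, a read loop that ends at end-of-file is usually enough. A
minimal sketch, assuming requests are handled one at a time; `serve` and the
`handle` callback are hypothetical, and in-memory buffers stand in for the
standard streams.

```python
import io
import json
import sys
from typing import BinaryIO, Callable, Optional


def serve(
    stdin: BinaryIO,
    stdout: BinaryIO,
    handle: Callable[[dict], Optional[dict]],
) -> None:
    """Hypothetical loop. Assumption: messages are processed sequentially."""
    # Iteration stops at end-of-file, i.e. once the client closes stdin.
    for line in stdin:
        response = handle(json.loads(line))
        # The callback returns None for notifications, which get no response.
        if response is not None:
            stdout.write(json.dumps(response).encode("utf-8") + b"\n")
            stdout.flush()
    print("stdin closed, exiting", file=sys.stderr)


def handle(message: dict) -> Optional[dict]:
    """Hypothetical handler that answers every request with an empty result."""
    if "id" not in message:
        return None
    return {"jsonrpc": "2.0", "id": message["id"], "result": {}}


output = io.BytesIO()
serve(io.BytesIO(b'{"jsonrpc":"2.0","id":1,"method":"tools/call"}\n'), output, handle)
```

A real server would pass `sys.stdin.buffer` and `sys.stdout.buffer` and let
the process end when `serve` returns.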

The server **MAY** initiate shutdown by closing its output stream to the
client and exiting.

## Unexpected Termination

If the server process exits unexpectedly, the client **SHOULD** restart it.
Any in-flight requests are lost; because the protocol is stateless, the client
can retry them against the fresh process. Active
[`subscriptions/listen`][subscriptions-listen] streams must also be
re-established after restart.
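
One possible recovery routine is sketched here. It assumes the client keeps
copies of its in-flight and `subscriptions/listen` requests, and it gives each
replayed request a new ID; `recover`, `launch`, `should_retry`, and `next_id`
are hypothetical names.

```python
import io
import itertools
import json
from typing import BinaryIO, Callable, Iterable


def recover(
    launch: Callable[[], BinaryIO],
    subscriptions: Iterable[dict],
    in_flight: Iterable[dict],
    should_retry: Callable[[dict], bool],
    next_id: Callable[[], int],
) -> BinaryIO:
    """Hypothetical helper: restart the server and replay saved requests."""
    # Hypothetical callback: starts a new process and returns its stdin.
    stdin = launch()
    # Subscriptions are always re-established; other retries are optional.
    replay = list(subscriptions) + [r for r in in_flight if should_retry(r)]
    for request in replay:
        # Give the saved request a new ID before replaying it.
        request["id"] = next_id()
        stdin.write(json.dumps(request).encode("utf-8") + b"\n")
    stdin.flush()
    return stdin


meta = {
    "io.modelcontextprotocol/protocolVersion": "2026-07-28",
    "io.modelcontextprotocol/clientCapabilities": {},
}

# BytesIO stands in for the new server's stdin; tool calls are not retried.
new_stdin = recover(
    io.BytesIO,
    [
        {
            "jsonrpc": "2.0",
            "id": 1,
            "method": "subscriptions/listen",
            "params": {
                "_meta": meta,
                "notifications": {"toolsListChanged": True},
            },
        }
    ],
    [
        {
            "jsonrpc": "2.0",
            "id": 2,
            "method": "tools/call",
            "params": {"_meta": meta, "name": "example_tool", "arguments": {}},
        }
    ],
    lambda request: request["method"] != "tools/call",
    itertools.count(3).__next__,
)
```

The `should_retry` hook exists because a lost request may already have had
side effects before the process exited, so a client may prefer not to repeat
it automatically.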

[sigterm]: https://pubs.opengroup.org/onlinepubs/9699919799/basedefs/signal.h.html

[terminateprocess]: https://learn.microsoft.com/windows/win32/api/processthreadsapi/nf-processthreadsapi-terminateprocess

[job-objects]: https://learn.microsoft.com/windows/win32/procthread/job-objects

## Backward Compatibility

A client that supports both modern (per-request-metadata) MCP versions and a
legacy version that requires an `initialize` handshake **SHOULD** probe with
[`server/discover`][server-discover] before sending any other request,
setting its preferred modern version in `_meta`. The probe has three
possible outcomes:

* The server returns a `DiscoverResult`: the server is modern. Select a
  mutually supported version from `supportedVersions` and continue.
* The server returns a recognized modern JSON-RPC error such as
  [`UnsupportedProtocolVersionError`][unsupported-version]: the server is
  modern but does not support the requested version. Use one of the versions
  in its advertised `supported` list. Do **not** fall back to `initialize`.
* The server returns any other error, or does not respond within a
  reasonable timeout: the server is legacy. Fall back to the `initialize`
  handshake.

The fallback **MUST NOT** be keyed to one specific error code: legacy servers
respond to unknown pre-`initialize` requests with implementation-defined
errors (commonly `-32601` or `-32602`) or not at all.
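
The three outcomes can be sketched as a decision function. It assumes a
timeout is represented as `None` and that the `supported` list is located in
the error's `data` member; `interpret_probe` is a hypothetical name, and
recognizing modern errors is left to a caller-supplied `is_modern_error`
predicate.

```python
from typing import Callable, Optional


def interpret_probe(
    response: Optional[dict],
    client_versions: list[str],
    is_modern_error: Callable[[dict], bool],
) -> tuple[str, Optional[str]]:
    """Hypothetical helper: return the era and, if modern, a version."""
    if response is None:
        # Assumption: None means the probe timed out.
        return "legacy", None
    if "result" in response:
        offered = response["result"]["supportedVersions"]
    elif is_modern_error(response["error"]):
        # Assumption: the advertised list is at error.data.supported.
        offered = response["error"].get("data", {}).get("supported", [])
    else:
        # Any unrecognized error selects the fallback, whatever its code.
        return "legacy", None
    # client_versions is ordered by preference; take the first shared one.
    for version in client_versions:
        if version in offered:
            return "modern", version
    # The server is modern, so falling back to initialize is not an option.
    raise RuntimeError("no mutually supported protocol version")
```

Matching positively on modern errors, rather than on legacy codes, keeps the
fallback independent of any single error code.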

A client that only supports modern versions does not need to probe, but
probing is still **RECOMMENDED**: some legacy servers do not validate that a
request arrives after `initialize` and would process an era-ambiguous method
(one that exists in both modern and legacy versions, such as `tools/call`)
under legacy semantics. Probing yields a
deterministic failure instead.

See [Versioning: Backward Compatibility][lifecycle-compat] for the era model
and a compatibility matrix for implementors.

[server-discover]: /specification/2026-07-28/schema#discoverrequest

[unsupported-version]: /specification/2026-07-28/schema#unsupportedprotocolversionerror

[lifecycle-compat]: /specification/2026-07-28/basic/versioning#backward-compatibility-with-initialization-based-versions