# Streamable HTTP
Source: https://modelcontextprotocol.io/specification/2026-07-28/basic/transports/streamable-http

> [!NOTE]
>
> Streamable HTTP was introduced in protocol version 2025-03-26 as a replacement
> for the [HTTP+SSE transport][http-sse] from protocol version 2024-11-05.

> [!NOTE]
>
> Revision 2026-07-28 changed the behavior of Streamable HTTP. Clients must
> handle backward compatibility correctly. Changes include:
>
> * Removal of the GET stream endpoint.
> * Removal of protocol-level sessions.
>
> See the [changelog](/specification/2026-07-28/changelog) and
> [Backward Compatibility](#backward-compatibility) below.

In the **Streamable HTTP** transport, the server operates as an independent
process that can handle multiple client connections. At a glance:

* The server exposes a single HTTP endpoint (the **MCP endpoint**) that
  accepts POST.
* The client sends every JSON-RPC request or notification as its own HTTP
  POST.
* The server answers each request with either a single JSON object or a
  [Server-Sent Events][sse] (SSE) stream scoped to that request, carrying
  request-related notifications followed by the final response.
* Server-to-client interactions (sampling, elicitation, roots) are embedded
  in results as input requests per
  [Multi Round-Trip Requests (MRTR)][mrtr] ([SEP-2322][sep-2322]).
* Long-lived change notifications (such as list changes and resource updates)
  are delivered on the response stream of a
  [`subscriptions/listen`][subscriptions-listen] request.

See [Message Flow](#message-flow) for sequence diagrams of these
interactions.

The server **MUST** provide a single HTTP endpoint path (hereafter referred to
as the **MCP endpoint**) that supports POST. For example, this could be a URL
like `https://example.com/mcp`.

[http-sse]: /specification/2024-11-05/basic/transports#http-with-sse

[sse]: https://en.wikipedia.org/wiki/Server-sent_events

## Security & Endpoint

When implementing the Streamable HTTP transport:

1. Servers **MUST** validate the `Origin` header on all incoming connections
   to prevent DNS rebinding attacks.
   * If the `Origin` header is present and invalid, servers **MUST** respond
     with HTTP 403 Forbidden. The HTTP response body **MAY** comprise a
     JSON-RPC *error response* that has no `id`.
2. When running locally, servers **SHOULD** bind only to localhost
   (127.0.0.1) rather than all network interfaces (0.0.0.0).
3. Servers **SHOULD** implement proper authentication for all connections.

Without these protections, attackers could use DNS rebinding to interact with
local MCP servers from remote websites.
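
The following non-normative sketch shows one way to apply the `Origin` rule.
The function name `check_origin` and the allowlist entries are assumptions made
for illustration.

```python
from typing import Optional

# Assumption: a hypothetical allowlist; a real deployment supplies its own.
ALLOWED_ORIGINS = frozenset({"http://localhost:3000", "http://127.0.0.1:3000"})


def check_origin(headers: dict[str, str]) -> Optional[int]:
    """Return the status to reject the request, or None to let it through."""
    # Header names are case-insensitive, so normalize them before the lookup.
    origin = {name.lower(): value for name, value in headers.items()}.get("origin")
    if origin is None or origin in ALLOWED_ORIGINS:
        return None
    # Present but invalid: 403 Forbidden; the JSON-RPC error body is optional.
    return 403
```

The comparison is an exact match on the whole origin. A prefix match would be
unsafe, because `http://localhost.attacker.example` also starts with
`http://localhost`.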

## Sending Messages

Every JSON-RPC message sent from the client **MUST** be a new HTTP POST
request to the MCP endpoint.

1. The client **MUST** use HTTP POST to send JSON-RPC messages.
2. The client **MUST** include an `Accept` header listing both
   `application/json` and `text/event-stream` as supported content types.
3. The client **MUST** include the [request metadata headers](#request-metadata)
   on each POST request.
4. The body of the HTTP POST **MUST** be a single JSON-RPC *request* or
   *notification*. The client **MUST NOT** send JSON-RPC *responses*.
5. If the body is a JSON-RPC *notification*:
   * If the server accepts it, the server **MUST** return HTTP status code
     `202 Accepted` with no body.
   * If the server cannot accept it, it **MUST** return an HTTP error status
     code (e.g., `400 Bad Request`). The HTTP response body **MAY** comprise
     a JSON-RPC *error response* that has no `id`.
6. If the body is a JSON-RPC *request*, the server **MUST** return either
   `Content-Type: application/json` (a single JSON object) or
   `Content-Type: text/event-stream` (an SSE response stream). The client
   **MUST** support both.
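
A minimal client-side sketch of these rules, assuming the caller has already
computed the request metadata headers. The helper names `build_post` and
`classify_reply`, and the strings returned by `classify_reply`, are
hypothetical.

```python
import json
import urllib.request
from typing import Any


def build_post(url: str, message: dict[str, Any],
               metadata: dict[str, str]) -> urllib.request.Request:
    """Wrap one JSON-RPC request or notification in its own HTTP POST."""
    if "method" not in message:
        raise ValueError("clients must not POST JSON-RPC responses")
    headers = {
        "Content-Type": "application/json",
        "Accept": "application/json, text/event-stream",
        **metadata,  # Assumption: request metadata headers built by the caller.
    }
    data = json.dumps(message).encode("utf-8")
    return urllib.request.Request(url, data=data, headers=headers, method="POST")


def classify_reply(message: dict[str, Any], status: int, content_type: str) -> str:
    """Decide how to read the server's reply (labels are hypothetical)."""
    if "id" not in message:
        # A notification has no `id`; only 202 signals acceptance.
        return "accepted" if status == 202 else "rejected"
    # Drop parameters such as "; charset=utf-8" before comparing media types.
    media_type = content_type.split(";")[0].strip().lower()
    if media_type == "application/json":
        return "json"
    if media_type == "text/event-stream":
        return "sse"
    raise ValueError(f"unexpected content type: {content_type}")
```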

> [!NOTE]
>
> This revision of the core protocol defines no client-to-server
> *notifications* over Streamable HTTP. The only client-sent notification in
> the core protocol, `notifications/cancelled`, is used only on the
> [stdio](/specification/2026-07-28/basic/transports/stdio) transport; on
> Streamable HTTP, closing the SSE response stream is itself the cancellation
> signal and no `notifications/cancelled` message is expected (see
> [Cancellation][cancellation]). The notification rules above describe the
> transport mechanics for a notification POST; header requirements for
> notification POSTs are not defined by this revision.

## Receiving Messages

When the server returns an SSE response stream
(`Content-Type: text/event-stream`):

* The server **MAY** send JSON-RPC *notifications* (for example,
  [`notifications/progress`][notifications-progress]
  or [`notifications/message`][notifications-message])
  before the final response. These notifications **MUST** relate to the
  originating client request.
* The server **MUST NOT** send independent JSON-RPC *requests* on this stream.
  Server-to-client interactions (sampling, elicitation, roots) are
  embedded as input requests inside an
  [`InputRequiredResult`][input-required-result] per
  [MRTR][mrtr] ([SEP-2322][sep-2322]), not delivered as separate requests on
  this or any other stream. This is a change from Streamable HTTP in protocol
  versions `2025-03-26` through `2025-11-25`, where servers could send such
  requests on SSE streams.
* The final JSON-RPC *response* **SHOULD** terminate the stream.
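
From the client's side, these rules reduce to a small dispatch loop. The
sketch below assumes the SSE events have already been decoded into JSON-RPC
objects; the name `read_response_stream`, the `on_notification` callback, and
the choice of exceptions are illustrative assumptions.

```python
from typing import Any, Callable, Iterable

Message = dict[str, Any]


def read_response_stream(messages: Iterable[Message], request_id: Any,
                         on_notification: Callable[[Message], None]) -> Message:
    """Forward notifications to the callback and return the final response."""
    for message in messages:
        if "method" in message:
            if "id" in message:
                # `method` plus `id` is a request, which this revision forbids.
                raise ValueError("server sent a request on a response stream")
            on_notification(message)
        elif message.get("id") == request_id:
            # The final response; stop reading even if the stream stays open.
            return message
        # Assumption: a response carrying some other `id` is skipped.
    raise ConnectionError("stream ended before the final response")
```

Returning as soon as the matching response arrives matters because stream
termination is only a **SHOULD**, so the client cannot rely on it.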

Long-lived notification streams are obtained by sending a
[`subscriptions/listen`][subscriptions-listen]
request. The server's response is itself an SSE stream that stays open and
delivers the change notifications the client opted in to (such as
`notifications/tools/list_changed` or `notifications/resources/updated`).
Request-scoped notifications like `notifications/progress` and
`notifications/message` are **not** delivered on the listen stream; they
flow only on the response stream of the request they relate to.

When initiating an SSE stream, servers **SHOULD** include the
`X-Accel-Buffering: no` header in the HTTP response. This instructs reverse
proxies that honor it (such as nginx) to disable response buffering, so that
each SSE event reaches the client as soon as it is sent. Without this header,
a proxy may accumulate events before forwarding them, which adds latency and
can make notifications such as progress updates arrive too late to be useful.
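
A rough server-side sketch of the response headers and event framing. The
`Cache-Control` header and the names `SSE_HEADERS`, `sse_event`, and
`write_events` are assumptions, and an in-memory buffer stands in for the
response socket.

```python
import io
import json
from typing import Any, BinaryIO, Iterable

SSE_HEADERS = {
    "Content-Type": "text/event-stream",
    "X-Accel-Buffering": "no",  # Ask reverse proxies not to buffer.
    "Cache-Control": "no-cache",  # Assumption: not required by this page.
}


def sse_event(message: dict[str, Any]) -> bytes:
    """Frame one JSON-RPC message as a single SSE event."""
    # json.dumps escapes newlines inside strings, so one `data:` line suffices.
    payload = json.dumps(message, separators=(",", ":"))
    return f"data: {payload}\n\n".encode("utf-8")  # Blank line ends the event.


def write_events(out: BinaryIO, messages: Iterable[dict[str, Any]]) -> None:
    """Write each message and flush it so the server does not buffer either."""
    for message in messages:
        out.write(sse_event(message))
        out.flush()


buffer = io.BytesIO()  # Hypothetical stand-in for the response body stream.
write_events(buffer, [{"jsonrpc": "2.0", "id": 1, "result": {}}])
```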

> [!NOTE]
>
> For long-lived streams (in particular the
> [`subscriptions/listen`][subscriptions-listen] response stream), servers are
> encouraged to periodically emit an SSE comment line (a line beginning with a
> colon, e.g. `:\r\n`) as a keep-alive. This keeps the connection from being
> closed by intermediaries or client idle timeouts during quiet periods when no
> notifications are flowing. Per the [SSE specification][sse], any line beginning
> with a colon is a comment that carries no event data; clients must ignore such
> lines and must not treat them as malformed input.
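
To show where keep-alive comments are discarded, here is a reduced SSE reader.
It assumes the input is already split into lines, handles only the `data`
field, and uses the hypothetical name `parse_sse`.

```python
from typing import Iterable, Iterator


def parse_sse(lines: Iterable[str]) -> Iterator[str]:
    """Yield the `data` payload of each complete SSE event."""
    data: list[str] = []
    for raw in lines:
        line = raw.rstrip("\r\n")
        if not line:
            # A blank line dispatches the buffered event, if it has any data.
            if data:
                yield "\n".join(data)
            data = []
        elif line.startswith(":"):
            continue  # Comment or keep-alive: carries no event data.
        else:
            field, _, value = line.partition(":")
            # Assumption: fields other than `data` are not needed here.
            if field == "data":
                # A single space after the colon is not part of the value.
                data.append(value[1:] if value.startswith(" ") else value)
```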

Resumable SSE streams via `Last-Event-ID` are not supported.

[notifications-progress]: /specification/2026-07-28/basic/patterns/progress

[notifications-message]: /specification/2026-07-28/server/utilities/logging

[input-required-result]: /specification/2026-07-28/schema#inputrequiredresult

[mrtr]: /specification/2026-07-28/basic/patterns/mrtr

[sep-2322]: /seps/2322-MRTR

[subscriptions-listen]: /specification/2026-07-28/basic/patterns/subscriptions

## Message Flow

The following diagrams illustrate the message flows on a single MCP endpoint.

**Requests and responses.** Each request is its own POST; the server chooses
per request whether to respond with a single JSON object or an SSE stream:

```mermaid theme={null}
sequenceDiagram
    participant Client
    participant Server

    note over Client,Server: Simple response
    Client->>Server: POST tools/call (JSON-RPC request)
    Server-->>Client: 200 OK, application/json<br/>JSON-RPC response

    note over Client,Server: Streaming response
    Client->>Server: POST tools/call (JSON-RPC request)
    note over Server: Opens SSE stream<br/>scoped to this request
    Server-->>Client: SSE: notifications/progress
    Server-->>Client: SSE: notifications/progress
    Server-->>Client: SSE: JSON-RPC response
    note over Client,Server: Stream closes

    note over Client,Server: Notification
    Client->>Server: POST (JSON-RPC notification)
    Server-->>Client: 202 Accepted
```

**Server-to-client interactions (MRTR).** When the server needs input from
the client (sampling, elicitation, or roots), it does not send its own
JSON-RPC request. It returns an
[`InputRequiredResult`][input-required-result] containing `inputRequests`,
and the client retries the original request with the matching
`inputResponses` (see [Multi Round-Trip Requests][mrtr]):

```mermaid theme={null}
sequenceDiagram
    participant Client
    participant Server

    Client->>Server: POST tools/call (id: 1)
    note over Server: Needs user input or<br/>an LLM completion
    Server-->>Client: InputRequiredResult<br/>(inputRequests: elicitation/create)
    note over Client: Gathers the requested input
    Client->>Server: POST tools/call (id: 2)<br/>(original params + inputResponses)
    Server-->>Client: Final result
```
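
The retry in this diagram can be sketched as a client loop. The exact shapes
are defined by [MRTR][mrtr]: `inputRequests` and `inputResponses` are maps
sharing the same keys, they and `requestState` sit directly in `result` and
`params`, and a `resultType` of `"input_required"` marks an
`InputRequiredResult`. The `post` and `answer` callbacks and the round limit
are hypothetical.

```python
from typing import Any, Callable

Json = dict[str, Any]


def call_with_input(post: Callable[[Json], Json], answer: Callable[[Json], Json],
                    method: str, params: Json, max_rounds: int = 5) -> Json:
    """POST a request, retrying with input responses until a final result."""
    extra: Json = {}
    # Each attempt is a new request with a new `id` and the original params.
    for request_id in range(1, max_rounds + 1):
        result = post({"jsonrpc": "2.0", "id": request_id, "method": method,
                       "params": {**params, **extra}})
        # `resultType` identifies an InputRequiredResult.
        if result.get("resultType") != "input_required":
            return result
        extra = {}
        if "inputRequests" in result:
            # Responses reuse the keys of the input requests.
            extra["inputResponses"] = {
                key: answer(request)
                for key, request in result["inputRequests"].items()
            }
        if "requestState" in result:
            extra["requestState"] = result["requestState"]  # Echoed unchanged.
    raise RuntimeError("server kept requesting input")
```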

**Change notifications.** Clients that want server-initiated change
notifications open a long-lived stream with
[`subscriptions/listen`][subscriptions-listen]; the response stream stays
open and carries only the notification types the client opted in to:

```mermaid theme={null}
sequenceDiagram
    participant Client
    participant Server

    Client->>Server: POST subscriptions/listen<br/>(notification filter)
    Server-->>Client: SSE: notifications/subscriptions/acknowledged
    note over Client,Server: Stream stays open
    Server-->>Client: SSE: notifications/tools/list_changed
    Server-->>Client: SSE: notifications/resources/updated
    note over Client,Server: Until the client or server closes the stream
```

## Cancellation

The server **MUST** treat closure of an SSE response stream as cancellation
of the request it belongs to. Because each request has its own response
stream, the transport-level disconnect is unambiguous. The server **SHOULD**
stop work on the cancelled request as soon as practical and **MUST NOT** send
any further messages for it. See
[Cancellation][cancellation] for the full rules.
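
One possible shape for this on an `asyncio` server is to race the work against
a disconnect signal. The sketch assumes the HTTP layer sets an
`asyncio.Event` when the stream closes; that event, the `send` callback, and
the name `serve_request` are hypothetical.

```python
import asyncio
from typing import Any, Awaitable, Callable


async def serve_request(work: Awaitable[Any], disconnected: asyncio.Event,
                        send: Callable[[Any], None]) -> bool:
    """Run `work`; return True if its result was sent, False if cancelled."""
    task = asyncio.ensure_future(work)
    # Assumption: the HTTP layer sets `disconnected` when the stream closes.
    closed = asyncio.ensure_future(disconnected.wait())
    await asyncio.wait({task, closed}, return_when=asyncio.FIRST_COMPLETED)
    closed.cancel()
    if disconnected.is_set():
        # Stop the work, wait for its cleanup, and send nothing further.
        task.cancel()
        await asyncio.gather(task, return_exceptions=True)
        return False
    send(task.result())
    return True
```

Checking `disconnected` before sending also covers the case where the work
finishes at the same moment the client goes away.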

[cancellation]: /specification/2026-07-28/basic/patterns/cancellation

## Request Metadata

The Streamable HTTP transport mirrors selected JSON-RPC body fields into HTTP
headers so that intermediaries (load balancers, gateways, observability
tooling) can route and inspect requests without parsing the body.

### Protocol Version Header

Every POST request to the MCP endpoint **MUST** include an
`MCP-Protocol-Version` header.

For example: `MCP-Protocol-Version: 2026-07-28`

The header value **MUST** match the
`io.modelcontextprotocol/protocolVersion` field carried in the request body's
`_meta`. If the values do not match, the server **MUST** reject the request
with `400 Bad Request` and a `HeaderMismatch` JSON-RPC error
(see [Server Validation](#server-validation)).

If the server does not implement the requested protocol version (whether the
version is unknown to the server, or is a known version the server has chosen
not to support), it **MUST** respond with `400 Bad Request` and an
[`UnsupportedProtocolVersionError`][unsupported-version]
listing its supported versions. See
[Versioning: Protocol Version Negotiation][lifecycle-version]
for the negotiation flow.

If the server does not implement the requested RPC method, it **MUST** respond
with `404 Not Found` and a JSON-RPC error with code `-32601`
(`Method not found`). The JSON-RPC error body distinguishes this case from a
`404` returned by a legacy [HTTP+SSE][http-sse] server that does not host the
modern MCP endpoint (see [Backward Compatibility](#backward-compatibility)).

A server that supports clients implementing protocol versions earlier than
`2025-06-18` (which did not define the `MCP-Protocol-Version` header) **MAY**
treat a request that omits the header as protocol version `2025-03-26`. A
server that does not support such clients **MUST** reject a request without
the header per [Server Validation](#server-validation).
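
These outcomes can be summarized for a server that supports only this
revision. The supported-version and method sets, the name `check_request`, and
the order of the checks are assumptions; building the full JSON-RPC error
bodies is left out.

```python
from typing import Any, Optional

VERSION_KEY = "io.modelcontextprotocol/protocolVersion"
# Assumption: a hypothetical server with one version and two methods.
SUPPORTED_VERSIONS = {"2026-07-28"}
METHODS = {"tools/list", "tools/call"}


def check_request(version_header: Optional[str],
                  body: dict[str, Any]) -> Optional[tuple[int, str]]:
    """Return (HTTP status, error name) on failure, or None if acceptable."""
    if version_header is None:
        # No support for pre-2025-06-18 clients, so the header is required.
        return 400, "HeaderMismatch"
    if version_header not in SUPPORTED_VERSIONS:
        return 400, "UnsupportedProtocolVersionError"
    meta = body.get("params", {}).get("_meta", {})
    if meta.get(VERSION_KEY) != version_header:
        return 400, "HeaderMismatch"
    if body.get("method") not in METHODS:
        return 404, "Method not found"  # JSON-RPC code -32601.
    return None
```

This sketch checks version support before comparing header and body, so a
client on an unsupported version learns which versions it could retry with.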

[unsupported-version]: /specification/2026-07-28/schema#unsupportedprotocolversionerror

[lifecycle-version]: /specification/2026-07-28/basic/versioning#protocol-version-negotiation

### Standard Request Headers

| Header Name | Source Field | Required For |
| - | - | - |
| `Mcp-Method` | `method` | All requests |
| `Mcp-Name` | `params.name` or `params.uri` | `tools/call`, `resources/read`, `prompts/get` requests |

These headers are **REQUIRED** for compliance.

If the `Mcp-Name` source value cannot be safely represented as a plain ASCII
header value, clients **MUST** encode it using the Base64 sentinel format
described in [Value Encoding](#value-encoding).

**`tools/call` request:**

```http theme={null}
POST /mcp HTTP/1.1
Host: example.com
Content-Type: application/json
Accept: application/json, text/event-stream
MCP-Protocol-Version: 2026-07-28
Mcp-Method: tools/call
Mcp-Name: get_weather

{
  "jsonrpc": "2.0",
  "id": 1,
  "method": "tools/call",
  "params": {
    "name": "get_weather",
    "arguments": {
      "location": "Seattle, WA"
    },
    "_meta": {
      "io.modelcontextprotocol/protocolVersion": "2026-07-28",
      "io.modelcontextprotocol/clientInfo": {
        "name": "ExampleClient",
        "version": "1.0.0"
      },
      "io.modelcontextprotocol/clientCapabilities": {}
    }
  }
}
```

**`resources/read` request:**

```http theme={null}
POST /mcp HTTP/1.1
Host: example.com
Content-Type: application/json
Accept: application/json, text/event-stream
MCP-Protocol-Version: 2026-07-28
Mcp-Method: resources/read
Mcp-Name: file:///projects/myapp/config.json

{
  "jsonrpc": "2.0",
  "id": 2,
  "method": "resources/read",
  "params": {
    "uri": "file:///projects/myapp/config.json",
    "_meta": {
      "io.modelcontextprotocol/protocolVersion": "2026-07-28",
      "io.modelcontextprotocol/clientInfo": {
        "name": "ExampleClient",
        "version": "1.0.0"
      },
      "io.modelcontextprotocol/clientCapabilities": {}
    }
  }
}
```

### Custom Headers from Tool Parameters

MCP servers **MAY** designate specific tool parameters to be mirrored into
HTTP headers using an `x-mcp-header` extension property in the parameter's
schema within the tool's `inputSchema`. See
[Tool Definitions][tool-definitions] for
details on how to annotate tool parameters.

While the use of `x-mcp-header` is optional for servers, clients **MUST**
support this feature. When a server's tool definition includes
`x-mcp-header` annotations, conforming clients **MUST** mirror the
designated parameter values into HTTP headers.

[tool-definitions]: /specification/2026-07-28/server/tools#x-mcp-header

#### Schema Extension

The `x-mcp-header` property specifies the name portion used to construct
the header name `Mcp-Param-{name}`.

**Constraints on `x-mcp-header` values**:

* **MUST NOT** be empty
* **MUST** match HTTP field-name token syntax (`1*tchar`, [RFC 9110 Section 5.1](https://datatracker.ietf.org/doc/html/rfc9110#section-5.1))
* **MUST NOT** contain control characters, including carriage return (CR, `\r`)
  or line feed (LF, `\n`)
* **MUST** be case-insensitively unique among all `x-mcp-header` values in
  the `inputSchema`
* **MUST** only be applied to parameters with primitive types (integer,
  string, boolean). Parameters with type `number` are not permitted.
  Integer values **MUST** be within the safe range for JavaScript
  (−2<sup>53</sup>+1 to 2<sup>53</sup>−1)
* **MUST** only be applied to properties that are *statically reachable*
  from the schema root: reachable via a chain consisting solely of
  `properties` keys. The chain **MUST NOT** pass through `items` (or any
  other array keyword), composition keywords (`oneOf`, `anyOf`, `allOf`,
  `not`), conditional keywords (`if`/`then`/`else`), or `$ref`. Nested
  object properties are permitted as long as every step in the chain is a
  `properties` key. An `x-mcp-header` annotation anywhere else is invalid,
  and so is the tool definition that contains it.

Header extraction is defined as reading the instance value at the exact
property path of the annotated property (the chain of `properties` keys
leading to it). If no value is present at that path in the call arguments,
the header is omitted.

Clients using the Streamable HTTP transport **MUST** reject tool definitions
where any `x-mcp-header` value violates these constraints. Rejection means
the client **MUST** exclude the invalid tool from the result of `tools/list`.
Clients **SHOULD** log a warning when rejecting a tool definition, including
the tool name and the reason for rejection. Excluding only the invalid tool
keeps a single malformed definition from blocking the use of other valid tools.
Clients using other transports (e.g., stdio) **MAY** ignore `x-mcp-header`
annotations entirely.
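
A client might check these constraints with something like the sketch below.
The helper names are hypothetical, and two simplifications are assumed: any
object key spelled `x-mcp-header` counts as an annotation, and a `type` given
as an array is rejected.

```python
import re
from typing import Any

KEY = "x-mcp-header"
TOKEN = re.compile(r"[!#$%&'*+\-.^_`|~0-9A-Za-z]+")  # RFC 9110 `1*tchar`.


def count_annotations(node: Any) -> int:
    """Count annotations anywhere in the schema, reachable or not."""
    if isinstance(node, dict):
        # Assumption: every occurrence of the key is an annotation.
        return (KEY in node) + sum(count_annotations(v) for v in node.values())
    if isinstance(node, list):
        return sum(count_annotations(v) for v in node)
    return 0


def header_params(input_schema: dict[str, Any]) -> dict[tuple[str, ...], str]:
    """Map property paths to header names; raise ValueError if invalid."""
    found: dict[tuple[str, ...], dict[str, Any]] = {}

    def walk(schema: dict[str, Any], path: tuple[str, ...]) -> None:
        # Follow `properties` only: this is the statically reachable set.
        for prop, sub in schema.get("properties", {}).items():
            if isinstance(sub, dict):  # Skip boolean schemas.
                if KEY in sub:
                    found[path + (prop,)] = sub
                walk(sub, path + (prop,))

    walk(input_schema, ())
    if count_annotations(input_schema) != len(found):
        raise ValueError("annotation is not statically reachable")
    seen: set[str] = set()
    for sub in found.values():
        name = sub[KEY]
        # The token pattern also rules out empty names and control characters.
        if not isinstance(name, str) or not TOKEN.fullmatch(name):
            raise ValueError(f"invalid header name: {name!r}")
        # Assumption: only a single primitive `type` string is accepted.
        if sub.get("type") not in ("string", "integer", "boolean"):
            raise ValueError(f"unsupported parameter type for {name}")
        if name.lower() in seen:
            raise ValueError(f"duplicate header name: {name}")
        seen.add(name.lower())
    return {path: sub[KEY] for path, sub in found.items()}
```

Comparing the total count with the reachable count catches annotations under
`items`, composition keywords, or conditional keywords without listing each
keyword separately.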

**Example tool definition:**

```json theme={null}
{
  "name": "execute_sql",
  "description": "Execute SQL on Google Cloud Spanner",
  "inputSchema": {
    "type": "object",
    "properties": {
      "region": {
        "type": "string",
        "description": "The region to execute the query in",
        "x-mcp-header": "Region"
      },
      "query": {
        "type": "string",
        "description": "The SQL query to execute"
      }
    },
    "required": ["region", "query"]
  }
}
```

**Resulting HTTP request:**

```http theme={null}
POST /mcp HTTP/1.1
Host: example.com
Content-Type: application/json
Accept: application/json, text/event-stream
MCP-Protocol-Version: 2026-07-28
Mcp-Method: tools/call
Mcp-Name: execute_sql
Mcp-Param-Region: us-west1

{
  "jsonrpc": "2.0",
  "id": 1,
  "method": "tools/call",
  "params": {
    "_meta": {
      "io.modelcontextprotocol/protocolVersion": "2026-07-28",
      "io.modelcontextprotocol/clientInfo": {
        "name": "ExampleClient",
        "version": "1.0.0"
      },
      "io.modelcontextprotocol/clientCapabilities": {}
    },
    "name": "execute_sql",
    "arguments": {
      "region": "us-west1",
      "query": "SELECT * FROM users"
    }
  }
}
```

#### Value Encoding

Clients **MUST** encode parameter values before including them in HTTP
headers to ensure safe transmission and prevent injection attacks.

**Type conversion**: Convert the parameter value to its string representation:

* `string`: Use the value as-is
* `integer`: Convert to decimal string representation (e.g., `42`, `-7`)
* `boolean`: Convert to lowercase `"true"` or `"false"`

Per [RFC 9110][rfc9110-values],
HTTP header field values must consist of visible ASCII characters
(0x21-0x7E), space (0x20), and horizontal tab (0x09). When a value cannot
be safely represented as a plain ASCII header value (e.g., it contains
non-ASCII characters, control characters, or has leading/trailing
whitespace), clients **MUST** use Base64 encoding of the UTF-8
representation with the following format:

```text theme={null}
Mcp-Param-{Name}: =?base64?{Base64EncodedValue}?=
```

The same encoding rule applies to the `Mcp-Name` header value. Tool and
prompt names are restricted to header-safe characters only at the **SHOULD**
level, so a name (or resource URI) that is not header-safe is carried as:

```text theme={null}
Mcp-Name: =?base64?{Base64EncodedValue}?=
```

The prefix `=?base64?` and suffix `?=` indicate that the value is
Base64-encoded. These markers are case-sensitive and **MUST** appear exactly
as shown (lowercase). Servers and intermediaries that need to inspect these
values **MUST** decode them accordingly. In particular, servers **MUST**
decode an encoded `Mcp-Name` or `Mcp-Param-{Name}` value before comparing it
to the corresponding request body value during
[Server Validation](#server-validation).

To avoid ambiguity, clients **MUST** also Base64-encode any plain-ASCII
value that matches the sentinel pattern (i.e., starts with `=?base64?`
and ends with `?=`).

**Encoding examples:**

| Original Value | Reason | Encoded Header Value |
| - | - | - |
| `"us-west1"` | Plain ASCII | `Mcp-Param-Region: us-west1` |
| `"Hello, 世界"` | Contains non-ASCII | `Mcp-Param-Greeting: =?base64?SGVsbG8sIOS4lueVjA==?=` |
| `" padded "` | Leading/trailing spaces | `Mcp-Param-Text: =?base64?IHBhZGRlZCA=?=` |
| `"line1\nline2"` | Contains newline | `Mcp-Param-Text: =?base64?bGluZTEKbGluZTI=?=` |
| `"=?base64?literal?="` | Matches sentinel pattern | `Mcp-Param-Val: =?base64?PT9iYXNlNjQ/bGl0ZXJhbD89?=` |
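
A minimal sketch of the conversion, encoding, and decoding rules, which
reproduces the examples in the table. The function names are hypothetical, and
Base64-encoding values that contain an interior tab is a conservative choice
assumed here.

```python
import base64
from typing import Union

PREFIX, SUFFIX = "=?base64?", "?="
MAX_SAFE_INTEGER = 2**53 - 1


def to_text(value: Union[str, int, bool]) -> str:
    """Apply the type conversion rules."""
    if isinstance(value, bool):  # Check first: bool is a subclass of int.
        return "true" if value else "false"
    if isinstance(value, int):
        if abs(value) > MAX_SAFE_INTEGER:
            raise ValueError("integer outside the JavaScript safe range")
        return str(value)
    if isinstance(value, str):
        return value
    raise TypeError("only string, integer, and boolean values are mirrored")


def encode_value(value: Union[str, int, bool]) -> str:
    """Return a header-safe value, using the sentinel format when needed."""
    text = to_text(value)
    # Assumption: tabs are treated as control characters and get encoded.
    printable = all(" " <= ch <= "~" for ch in text)
    padded = text != text.strip(" ")
    looks_encoded = text.startswith(PREFIX) and text.endswith(SUFFIX)
    if printable and not padded and not looks_encoded:
        return text
    payload = base64.b64encode(text.encode("utf-8")).decode("ascii")
    return PREFIX + payload + SUFFIX


def decode_value(header: str) -> str:
    """Invert `encode_value`; raises ValueError on a malformed payload."""
    if header.startswith(PREFIX) and header.endswith(SUFFIX):
        payload = header[len(PREFIX):-len(SUFFIX)]
        return base64.b64decode(payload, validate=True).decode("utf-8")
    return header
```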

[rfc9110-values]: https://datatracker.ietf.org/doc/html/rfc9110#name-field-values

#### Client Behavior

When constructing a `tools/call` request over Streamable HTTP, the client
**MUST**:

1. Extract the values for any standard headers from the request body (e.g.,
   `method`, `params.name`, `params.uri`).
2. Append the `Mcp-Method` header and, if applicable, the `Mcp-Name` header to
   the request.
3. Inspect the tool's `inputSchema` for properties marked with
   `x-mcp-header` and extract the value at each annotated property's exact
   property path, omitting the header when no value is present (see
   [Schema Extension](#schema-extension)).
4. Encode the values according to the [Value Encoding](#value-encoding)
   rules.
5. Append an `Mcp-Param-{Name}: {Value}` header to the request for each
   extracted value.

If the server rejects a request with a
[`HeaderMismatch`](#server-validation) error because required
`Mcp-Param-*` headers are missing or do not match the body, the client
**SHOULD** call `tools/list` to check for changes to the tool's
`inputSchema`, then retry the original request with the appropriate
headers.
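
The numbered construction steps can be sketched as follows. It is assumed that
the caller supplies `annotated`, a map from property path to `x-mcp-header`
name taken from the `inputSchema`, and `encode`, a function implementing the
[Value Encoding](#value-encoding) rules; both, like the function names, are
hypothetical.

```python
from typing import Any, Callable


def extract(arguments: Any, path: tuple[str, ...]) -> Any:
    """Read the value at the exact property path, or None if it is absent."""
    node = arguments
    for key in path:
        if not isinstance(node, dict) or key not in node:
            return None
        node = node[key]
    return node


def tool_call_headers(request: dict[str, Any],
                      annotated: dict[tuple[str, ...], str],
                      encode: Callable[[Any], str]) -> dict[str, str]:
    """Mirror body fields of a `tools/call` request into metadata headers."""
    params = request["params"]
    headers = {
        "MCP-Protocol-Version":
            params["_meta"]["io.modelcontextprotocol/protocolVersion"],
        "Mcp-Method": request["method"],
        # Assumption: `encode` applies the Value Encoding rules.
        "Mcp-Name": encode(params["name"]),
    }
    for path, name in annotated.items():
        value = extract(params.get("arguments", {}), path)
        # Omit absent and null values, but keep falsy ones such as 0 or False.
        if value is not None:
            headers[f"Mcp-Param-{name}"] = encode(value)
    return headers
```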

#### Server Behavior for Custom Headers

Intermediaries that do not recognize an `Mcp-Param-{Name}` header
**MUST** forward it and otherwise ignore it, as required by the
[HTTP Semantics RFC][http-semantics].

Servers **MUST** reject requests with a recognized `Mcp-Param-{Name}` header
that contains invalid characters (see [Value Encoding](#value-encoding)).

Any server that processes the message body **MUST** validate that header
values (after decoding, if Base64-encoded) match the corresponding
values in the request body. Servers **MUST** reject requests with a
`400 Bad Request` HTTP status and JSON-RPC error code `-32020`
(`HeaderMismatch`) if any validation fails.

| Scenario | Client Behavior | Server Behavior |
| - | - | - |
| Parameter value provided | Client MUST include the header | Server MUST validate header matches body |
| Parameter value is `null` | Client MUST omit the header | Server MUST NOT expect the header |
| Parameter not in arguments | Client MUST omit the header | Server MUST NOT expect the header |
| Client omits header but value is in body | Non-conforming client | Server MUST reject the request |
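
The table can be read as a predicate over one header and one body value. In
this sketch the name `param_matches` is hypothetical, and two behaviors are
assumptions: a header with no body value counts as a mismatch, and numeric
headers are limited to plain decimal notation.

```python
import base64
import re
from decimal import Decimal
from typing import Any, Optional

PREFIX, SUFFIX = "=?base64?", "?="
# Assumption: no exponents, underscores, or leading "+" in numeric headers.
DECIMAL = re.compile(r"-?[0-9]+(\.[0-9]+)?")


def param_matches(header: Optional[str], value: Any) -> bool:
    """Check one `Mcp-Param-*` header; `value` is None if null or absent."""
    if value is None:
        # Assumption: an unexpected header is rejected, not ignored.
        return header is None
    if header is None:
        return False  # The value is in the body but the header is missing.
    if not all(ch == "\t" or " " <= ch <= "~" for ch in header):
        return False  # Invalid characters.
    text = header
    if header.startswith(PREFIX) and header.endswith(SUFFIX):
        try:
            payload = header[len(PREFIX):-len(SUFFIX)]
            text = base64.b64decode(payload, validate=True).decode("utf-8")
        except ValueError:  # Malformed Base64 or invalid UTF-8.
            return False
    if isinstance(value, bool):  # Check first: bool is a subclass of int.
        return text == ("true" if value else "false")
    if isinstance(value, (int, float)):
        # Compare numerically, so "42" matches a body value parsed as 42.0.
        return bool(DECIMAL.fullmatch(text)) and Decimal(text) == Decimal(value)
    return text == value
```

A `False` result corresponds to `400 Bad Request` with error code `-32020`.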

[http-semantics]: https://www.rfc-editor.org/rfc/rfc9110.html#name-field-names

### Case Sensitivity

Header names (called "field names" in
[RFC 9110][rfc9110-names])
are case-insensitive. Clients and servers **MUST** use case-insensitive
comparisons for header names. Header *values* (such as method names) are
case-sensitive.

[rfc9110-names]: https://datatracker.ietf.org/doc/html/rfc9110#name-field-names

### Server Validation

Servers that process the request body **MUST** reject requests where the
values specified in the headers do not match the corresponding values in the
request body. This prevents potential security vulnerabilities when
different components in the network rely on different sources of truth
(e.g., a load balancer routing on the header value while the MCP server
executes based on the body value).

> [!NOTE]
>
> When validating integer parameter values, servers **SHOULD** compare the
> header value and the body value numerically rather than as strings (e.g.,
> `42.0` and `42` are considered equal).

When rejecting a request due to header validation failure, servers **MUST**
return HTTP status `400 Bad Request` and **MUST** include a JSON-RPC error
response using the following error code:

| Code | Name | Description |
| - | - | - |
| `-32020` | [`HeaderMismatch`](/specification/2026-07-28/schema#headermismatcherror) | The HTTP headers do not match the corresponding values in the request body, or required headers are missing/malformed. |

This error code is allocated from the sub-range the MCP specification
reserves for protocol-defined errors. See
[Error Codes](/specification/2026-07-28/basic/index#error-codes).

**Example error response:**

```json theme={null}
{
  "jsonrpc": "2.0",
  "id": 1,
  "error": {
    "code": -32020,
    "message": "Header mismatch: Mcp-Name header value 'foo' does not match body value 'bar'"
  }
}
```

Validation failure conditions include:

* A required standard header (`MCP-Protocol-Version`, `Mcp-Method`,
  `Mcp-Name`) is missing.
* A header value does not match the corresponding request body value.
  For headers that permit the Base64 sentinel encoding (`Mcp-Name` and
  `Mcp-Param-{Name}`), servers **MUST** decode encoded values (see
  [Value Encoding](#value-encoding)) before comparing them to the body value.
* A header value contains invalid characters.
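
For the standard headers, these conditions might be checked as in the sketch
below. The function names and the wording of the messages for missing or
malformed headers are assumptions; the mismatch message follows the example
error response.

```python
import base64
from typing import Any, Optional

VERSION_KEY = "io.modelcontextprotocol/protocolVersion"
NAME_SOURCE = {"tools/call": "name", "prompts/get": "name", "resources/read": "uri"}
PREFIX, SUFFIX = "=?base64?", "?="


def find_mismatch(headers: dict[str, str], body: dict[str, Any]) -> Optional[str]:
    """Describe the first validation failure, or return None."""
    # Names compare case-insensitively; values stay case-sensitive.
    received = {name.lower(): value for name, value in headers.items()}
    params = body.get("params", {})
    expected = {
        "MCP-Protocol-Version": params.get("_meta", {}).get(VERSION_KEY),
        "Mcp-Method": body["method"],
    }
    if body["method"] in NAME_SOURCE:
        expected["Mcp-Name"] = params.get(NAME_SOURCE[body["method"]])
    for name, want in expected.items():
        got = received.get(name.lower())
        if got is None:
            return f"{name} header is missing"  # Assumed wording.
        if not all(ch == "\t" or " " <= ch <= "~" for ch in got):
            return f"{name} header contains invalid characters"
        # Among the standard headers, only Mcp-Name may be Base64-encoded.
        if name == "Mcp-Name" and got.startswith(PREFIX) and got.endswith(SUFFIX):
            try:
                payload = got[len(PREFIX):-len(SUFFIX)]
                got = base64.b64decode(payload, validate=True).decode("utf-8")
            except ValueError:
                return f"{name} header is malformed"
        if got != want:
            return f"{name} header value '{got}' does not match body value '{want}'"
    return None


def validate(headers: dict[str, str],
             body: dict[str, Any]) -> Optional[tuple[int, dict[str, Any]]]:
    """Return (400, HeaderMismatch error response) on failure, else None."""
    problem = find_mismatch(headers, body)
    if problem is None:
        return None
    error = {"code": -32020, "message": f"Header mismatch: {problem}"}
    return 400, {"jsonrpc": "2.0", "id": body["id"], "error": error}
```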

> [!NOTE]
>
> Intermediaries **MUST** return an appropriate HTTP error status (e.g.,
> `400 Bad Request`) for validation failures but are not required to return
> a JSON-RPC error response.

> [!NOTE]
>
> Intermediaries that enforce policy based on mirrored headers (e.g., routing
> or rate-limiting by tenant) **SHOULD** verify that the `MCP-Protocol-Version`
> header indicates a version that requires header–body validation. If the
> version is older or the header is absent, the intermediary **SHOULD** reject
> the request rather than trusting unvalidated header values.

> [!NOTE]
>
> An [MRTR][mrtr] retry has the same `Mcp-Method` and `Mcp-Name` as the original
> request. Only `inputResponses` or `requestState` in the body identifies it as a retry.

## Backward Compatibility

A client that supports both modern (per-request-metadata) MCP versions and a
legacy version that requires an `initialize` handshake **MAY** detect which
era the server implements by attempting a modern request first. On
`400 Bad Request`, the client **SHOULD** inspect the response body before
falling back: modern servers also use `400` for
[`UnsupportedProtocolVersionError`][unsupported-version],
`MissingRequiredClientCapabilityError`, and header-validation failures.

* If the body contains a recognized modern JSON-RPC error, the server speaks
  a modern version of MCP. Retry using the advertised `supported` versions
  or correct the request, rather than falling back.
* If the body is empty or is not a recognized modern JSON-RPC error, fall
  back to `initialize` and continue with the legacy version for subsequent
  requests.
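
A small sketch of this decision for a `400` response body. It assumes that a
modern error is recognized by its `code` alone and that the caller supplies
the set of modern codes from the schema; the name `after_bad_request` and its
return labels are hypothetical.

```python
import json


def after_bad_request(body: bytes, modern_codes: set[int]) -> str:
    """Choose the next step after a modern request failed with HTTP 400."""
    try:
        message = json.loads(body)
    except ValueError:  # Empty, non-JSON, or undecodable body.
        return "fall-back-to-initialize"
    error = message.get("error") if isinstance(message, dict) else None
    code = error.get("code") if isinstance(error, dict) else None
    # Assumption: membership in `modern_codes` is what "recognized" means.
    if isinstance(code, int) and code in modern_codes:
        return "retry-modern"
    return "fall-back-to-initialize"
```

A legacy server may also answer with a well-formed JSON-RPC error, so the
presence of an `error` object alone is not enough to identify a modern server.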

See [Versioning: Backward Compatibility][lifecycle-compat] for the era model
and a compatibility matrix for implementors.

### Earlier Streamable HTTP Revisions

Protocol versions `2025-03-26` through [`2025-11-25`](/specification/2025-11-25/basic/transports)
also used the Streamable HTTP transport, but in a different shape:

* Servers could assign a session via the `Mcp-Session-Id` header (terminated
  with HTTP DELETE).
* Clients could open a standalone SSE stream with HTTP GET to receive
  server-initiated messages.
* Servers could send JSON-RPC *requests* on SSE streams.
* Streams were resumable via `Last-Event-ID`.

None of these mechanisms are part of this revision.

A server that supports only this revision and receives such traffic from an
older client **SHOULD** respond as follows:

* HTTP GET or DELETE to the MCP endpoint: respond with
  `405 Method Not Allowed`.
* An `Mcp-Session-Id` header on a request: ignore it, and do not mint or echo
  session IDs.
* A `Last-Event-ID` header: ignore it; streams are not resumable.
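
One way to apply these rules is a pre-dispatch filter. The names below are
hypothetical, and dropping the legacy headers before dispatch is just one
assumed way of ignoring them. The `Allow` header is included because RFC 9110
requires it on a `405` response.

```python
from typing import Optional

LEGACY_HEADERS = {"mcp-session-id", "last-event-id"}  # Lowercase for matching.


def reject_legacy_method(http_method: str) -> Optional[tuple[int, dict[str, str]]]:
    """Return (status, response headers) for GET and DELETE, else None."""
    if http_method in ("GET", "DELETE"):
        return 405, {"Allow": "POST"}
    return None


def drop_legacy_headers(headers: dict[str, str]) -> dict[str, str]:
    """Remove session and resumption headers so handlers cannot echo them."""
    # Assumption: removal is how this server "ignores" the headers.
    return {name: value for name, value in headers.items()
            if name.lower() not in LEGACY_HEADERS}
```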

Servers and clients that need to interoperate with counterparts speaking
those protocol versions implement the behavior described in the corresponding
revision (for example,
[2025-11-25: Streamable HTTP](/specification/2025-11-25/basic/transports#streamable-http)),
in addition to the version-negotiation fallback described above.

### HTTP+SSE Transport (2024-11-05)

> [!WARNING]
>
> **Deprecated**: The [HTTP+SSE transport][http-sse] from protocol version
> `2024-11-05` has been deprecated since protocol version `2025-03-26` and is
> classified as Deprecated under the [feature lifecycle
> policy](/community/feature-lifecycle#deprecating-a-feature)
> ([SEP-2596](https://github.com/modelcontextprotocol/modelcontextprotocol/pull/2596)).
> New implementations **SHOULD NOT** adopt it; existing implementations
> **SHOULD** migrate to [Streamable
> HTTP](/specification/2026-07-28/basic/transports/streamable-http). It is
> eligible for removal in a future revision; see the [deprecated features
> registry](/specification/2026-07-28/deprecated).

Clients and servers can maintain backward compatibility with the
deprecated [HTTP+SSE transport][http-sse] (from
protocol version 2024-11-05) as follows:

**Servers** wanting to support older clients should:

* Continue to host both the SSE and POST endpoints of the old transport,
  alongside the new "MCP endpoint" defined for the Streamable HTTP transport.
  * It is also possible to combine the old POST endpoint and the new MCP
    endpoint, but this may introduce unneeded complexity.

**Clients** wanting to support older servers should:

1. Accept an MCP server URL from the user, which may point to a server using
   either the old transport or the new one.
2. Attempt to POST a request to the server URL, with an `Accept` header as
   defined in [Sending Messages](#sending-messages):
   * If it succeeds, the client can assume this is a server supporting the
     new Streamable HTTP transport.
   * If it fails with HTTP status code `400 Bad Request`, `404 Not Found`,
     or `405 Method Not Allowed` **and** the response body is not a
     recognized modern JSON-RPC error (a modern server returns one for
     unsupported version, unknown method, or header-validation failure):
     * Issue a GET request to the server URL, expecting that this will open
       an SSE stream and return an `endpoint` event as the first event.
     * When the `endpoint` event arrives, the client can assume this is a
       server running the old HTTP+SSE transport, and should use that
       transport for all subsequent communication.
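
The client steps can be sketched with the network calls abstracted away. The
three callbacks, the return labels, and raising `ConnectionError` when nothing
matches are assumptions; the fallback to `initialize` for earlier Streamable
HTTP revisions is not covered.

```python
from typing import Callable, Optional


def detect_transport(post: Callable[[], tuple[int, bytes]],
                     first_sse_event: Callable[[], Optional[str]],
                     is_modern_error: Callable[[bytes], bool]) -> str:
    """Probe a server URL and report which transport it appears to speak."""
    # Hypothetical callback: POSTs a request, returns (status, body).
    status, body = post()
    if 200 <= status < 300:
        return "streamable-http"
    if status in (400, 404, 405):
        if is_modern_error(body):
            # A modern server rejected this request; do not fall back.
            return "streamable-http"
        # Hypothetical callback: issues a GET, returns the first event's type.
        if first_sse_event() == "endpoint":
            return "http+sse"
    raise ConnectionError(f"could not identify the transport (HTTP {status})")
```

In practice `first_sse_event` would need a timeout, since a server can accept
the GET and then send nothing.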

[lifecycle-compat]: /specification/2026-07-28/basic/versioning#backward-compatibility-with-initialization-based-versions